# LlamaIndex <> Claude Cookbooks

[LlamaIndex](https://github.com/run-llama/llama_index) is a data framework for LLM-based applications that benefit from context augmentation.
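
As a rough illustration of context augmentation, the sketch below retrieves the text most relevant to a question and places it in the prompt. It uses only the standard library and does not call LlamaIndex or Claude. The helper names (`tokenize`, `retrieve`, `build_prompt`), the sample chunks, and the prompt layout are hypothetical, and word overlap is swapped in for the embedding similarity a RAG pipeline would typically use.

```python
import re


# Hypothetical helpers for illustration only; not part of the LlamaIndex API.
def tokenize(text):
    """Return the set of lowercase alphanumeric words in text."""
    return set(re.findall(r"[a-z0-9]+", text.lower()))


def retrieve(question, chunks, top_k=1):
    """Return the top_k chunks sharing the most words with the question."""
    # Assumption: word overlap stands in for embedding similarity.
    words = tokenize(question)
    ranked = sorted(chunks, key=lambda c: len(words & tokenize(c)), reverse=True)
    return ranked[:top_k]


def build_prompt(question, chunks, top_k=1):
    """Place the retrieved chunks ahead of the question (assumed layout)."""
    context = "\n".join(retrieve(question, chunks, top_k))
    return f"Context:\n{context}\n\nQuestion: {question}"


# Made-up sample data.
chunks = ["The office opens at 9 am.", "Lunch is served at noon."]
prompt = build_prompt("When does the office open?", chunks)
print(prompt)
```

The resulting prompt is what an application would send to the model, so the answer can draw on the supplied text rather than on training data alone.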

Here we provide cookbooks for building LLM applications using Anthropic's Claude models and LlamaIndex.

1. `Basic_RAG_With_LlamaIndex.ipynb` - Notebook to help you build RAG pipelines with LlamaIndex.
2. `Router_Query_Engine.ipynb` - Notebook to help you use `RouterQueryEngine` to route user queries to different indices.
3. `SubQuestion_Query_Engine` - Notebook to help you to use `SubQuestionQueryEngine` to answer complex user queries spanning multiple documents.
4. `ReAct_Agent.ipynb` - Notebook to help you to use `ReActAgent` for using Tools and QueryEngine Tools.
5.  `Multi_Document_Agents.ipynb` - Notebook to help you build an efficient RAG pipeline for a large number of documents.
6.  `Multi_Modal.ipynb` - Notebook to help you build Multi-Modal applications using LlamaIndex.
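
Notebooks 2 and 3 cover two related patterns: routing a query to an index, and answering a complex query through smaller sub-questions. Here is a minimal standard-library sketch of the difference, not the LlamaIndex implementation. All names (`ENGINES`, `KEYWORDS`, `route`, `answer_with_sub_questions`) and the sample indices are hypothetical. Keyword matching, splitting on "and", and joining strings are swapped in for the selection, decomposition, and synthesis steps that an LLM would typically perform.

```python
import re

# Hypothetical stand-ins for query engines built over two different indices.
ENGINES = {
    "billing": lambda query: f"[billing] {query}",
    "setup": lambda query: f"[setup] {query}",
}

# Assumption: keywords replace the LLM's choice of engine.
KEYWORDS = {
    "billing": {"invoice", "refund"},
    "setup": {"install", "configure"},
}


def route(query):
    """Send the whole query to the engine with the most keyword matches."""
    words = set(re.findall(r"[a-z]+", query.lower()))
    # On a tie, max() keeps the first engine listed in KEYWORDS.
    name = max(KEYWORDS, key=lambda n: len(words & KEYWORDS[n]))
    return ENGINES[name](query)


def answer_with_sub_questions(query):
    """Split the query, answer each part separately, and join the answers."""
    # Assumption: splitting on " and " replaces LLM-generated sub-questions.
    sub_questions = [part.strip() for part in query.split(" and ")]
    # Assumption: joining lines replaces LLM synthesis of a final answer.
    return "\n".join(route(sub) for sub in sub_questions)


print(route("Where is my invoice?"))
print(answer_with_sub_questions("How do I install it and where is my invoice?"))
```

In this sketch, routing fits a question that one index can answer, while sub-questions fit a query whose parts need different sources.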

- [Documentation](https://docs.llamaindex.ai/en/stable/)
- [Discord](https://discord.gg/dGcwcsnxhU)
- [Twitter](https://twitter.com/llama_index)
- [LinkedIn](https://www.linkedin.com/company/llamaindex/)